# aws-sig-v4-test-suite fixtures

This directory holds a subset of the official AWS Signature Version 4 test
suite (`aws-sig-v4-test-suite`), vendored from the copy shipped in
[boto/botocore](https://github.com/boto/botocore/tree/develop/tests/unit/auth/aws4_testsuite)
(Apache License 2.0; see NOTICE). `test/sandbox/aws-sigv4.test.ts` uses these
vectors to pin the proxy's SigV4 re-signer to the suite's expected output.

Each vector directory holds:

- `<name>.req` — the raw HTTP request to sign
- `<name>.creq` — the expected canonical request
- `<name>.sts` — the expected string to sign
- `<name>.authz` — the expected Authorization header
- `<name>.sreq` — the expected signed request (not consumed by the tests)
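
The files form a chain: in SigV4, the last line of the string to sign is the
hex SHA-256 digest of the canonical request. A minimal sketch of loading one
vector and checking that link, assuming each directory is named after its
vector and the files use LF line endings (`Vector`, `loadVector`, and
`stsMatchesCreq` are hypothetical names, not helpers from the test file):

```typescript
import { createHash } from "node:crypto";
import * as fs from "node:fs";
import * as path from "node:path";

// Hypothetical shape; .sreq is omitted because the tests do not consume it.
interface Vector {
  req: string;
  creq: string;
  sts: string;
  authz: string;
}

// Hypothetical loader. Assumes the layout <root>/<name>/<name>.<ext>.
function loadVector(root: string, name: string): Vector {
  const read = (ext: string): string =>
    fs.readFileSync(path.join(root, name, `${name}.${ext}`), "utf8");
  // Drop one trailing newline, if any, so it does not change the digest.
  const trimEol = (s: string): string => s.replace(/\n$/, "");
  return {
    req: read("req"), // left untouched: it may end in a request body
    creq: trimEol(read("creq")),
    sts: trimEol(read("sts")),
    authz: trimEol(read("authz")),
  };
}

// Hypothetical check: the last .sts line should be hex(SHA-256(.creq)).
function stsMatchesCreq(v: Vector): boolean {
  const digest = createHash("sha256").update(v.creq, "utf8").digest("hex");
  return v.sts.split("\n").pop() === digest;
}
```

A mismatch here points at a damaged fixture (for example, rewritten line
endings) rather than at the signer.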

All vectors are signed with the suite's fixed parameters: access key ID
`AKIDEXAMPLE`, secret access key `wJalrXUtnFEMI/K7MDENG+bPxRfiCYEXAMPLEKEY`,
region `us-east-1`, service `service`, and timestamp `20150830T123600Z`.
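
Because these values are fixed, a vector's `.sts` and `.authz` follow from its
`.creq` alone. A minimal sketch of the standard SigV4 steps, assuming the
canonical request has LF line endings and no trailing newline
(`signCanonicalRequest` is a hypothetical name; this is not the proxy's
re-signer):

```typescript
import { createHash, createHmac } from "node:crypto";

// Fixed suite parameters.
const ACCESS_KEY = "AKIDEXAMPLE";
const SECRET_KEY = "wJalrXUtnFEMI/K7MDENG+bPxRfiCYEXAMPLEKEY";
const REGION = "us-east-1";
const SERVICE = "service";
const AMZ_DATE = "20150830T123600Z";
const ALGORITHM = "AWS4-HMAC-SHA256";

const hmac = (key: string | Buffer, data: string): Buffer =>
  createHmac("sha256", key).update(data, "utf8").digest();

// Hypothetical helper. Assumes LF endings and no trailing newline in creq.
function signCanonicalRequest(creq: string): { sts: string; authz: string } {
  const day = AMZ_DATE.slice(0, 8); // YYYYMMDD part of the timestamp
  const scope = `${day}/${REGION}/${SERVICE}/aws4_request`;

  // String to sign: algorithm, timestamp, scope, hash of the canonical request.
  const creqHash = createHash("sha256").update(creq, "utf8").digest("hex");
  const sts = [ALGORITHM, AMZ_DATE, scope, creqHash].join("\n");

  // Signing key: HMAC chain over date, region, service, and the terminator.
  const kDate = hmac(`AWS4${SECRET_KEY}`, day);
  const kRegion = hmac(kDate, REGION);
  const kService = hmac(kRegion, SERVICE);
  const kSigning = hmac(kService, "aws4_request");
  const signature = hmac(kSigning, sts).toString("hex");

  // The signed-headers list is the second-to-last canonical request line.
  const lines = creq.split("\n");
  const signedHeaders = lines[lines.length - 2];

  const authz =
    `${ALGORITHM} Credential=${ACCESS_KEY}/${scope}, ` +
    `SignedHeaders=${signedHeaders}, Signature=${signature}`;
  return { sts, authz };
}
```

Comparing each stage against its own file narrows down a failure: a `.creq`
mismatch points at canonicalization, while a matching `.sts` with a wrong
`.authz` points at key derivation or header formatting.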
