# tlsTerminate test fixture CA

`ca.crt` / `ca.key` are a **test-only** self-signed CA used by
`test/sandbox/mitm-ca.test.ts`. The private key is committed on purpose: it is
never used outside the test suite, and nothing else must ever trust this CA.

Generated with:

```sh
openssl req -x509 -newkey rsa:2048 -nodes -sha256 \
  -keyout ca.key -out ca.crt -days 36500 \
  -subj '/CN=srt-test-ca DO NOT TRUST/O=sandbox-runtime test fixture' \
  -addext 'basicConstraints=critical,CA:TRUE' \
  -addext 'keyUsage=critical,keyCertSign,cRLSign' \
  -addext 'subjectKeyIdentifier=hash'
```

The `-addext` lines make this an X.509 v3 certificate with basicConstraints,
keyUsage, and a subject key identifier (SKI), so the
`openssl verify -x509_strict` test in `mitm-leaf.test.ts` accepts it as an
issuer. Regenerate with the same command if the files are ever lost or need
rotating.
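
To sanity-check a regenerated pair by hand, one option is to sign a throwaway
leaf with it and run the same strict verification. This is a minimal sketch,
not the logic in `mitm-leaf.test.ts`: the `check_ca` helper, the `leaf.test`
name, and the leaf's extensions are hypothetical choices for illustration.

```sh
# check_ca is a hypothetical helper: check_ca <ca.crt> <ca.key>
# The ( ... ) body runs in a subshell, so set -e and the trap stay local.
check_ca() (
  set -e
  ca_crt=$1
  ca_key=$2
  tmp=$(mktemp -d)
  trap 'rm -rf "$tmp"' EXIT

  # Throwaway leaf key and CSR (leaf.test is an assumed name).
  openssl req -new -newkey rsa:2048 -nodes -subj '/CN=leaf.test' \
    -keyout "$tmp/leaf.key" -out "$tmp/leaf.csr"

  # Assumed leaf extensions. keyid:always copies the CA's SKI into the
  # leaf's authority key identifier and fails if the CA has no SKI.
  printf '%s\n' \
    'basicConstraints=critical,CA:FALSE' \
    'keyUsage=critical,digitalSignature,keyEncipherment' \
    'subjectAltName=DNS:leaf.test' \
    'authorityKeyIdentifier=keyid:always' > "$tmp/leaf.ext"

  # Sign the leaf. -set_serial avoids needing a serial file next to the CA.
  openssl x509 -req -sha256 -days 1 -set_serial 1 \
    -in "$tmp/leaf.csr" -CA "$ca_crt" -CAkey "$ca_key" \
    -extfile "$tmp/leaf.ext" -out "$tmp/leaf.crt"

  # Exits non-zero unless the leaf chains to the CA under strict checks.
  openssl verify -x509_strict -CAfile "$ca_crt" "$tmp/leaf.crt"
)
```

Run `check_ca ca.crt ca.key` from this directory. The signing step also fails
if `ca.key` does not match `ca.crt`, which catches a half-finished rotation.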
